# Working in this repo

This is the single agent loop kit: a Claude Code skill (`skill/`), four scripts, a reference
loop, and a runnable example. `README.md` has the map.

## If the person wants to try the kit

Follow `examples/support-desk/RUNBOOK.md`. During the audit, do not open
`examples/support-desk/ANSWER-KEY.md`, `examples/support-desk/single_loop/` or
`examples/support-desk/example-run/`. They give away the verdicts the audit is supposed to
reach from the code and traces.

## If the person wants to use it on their own system

The skill belongs in their agent repo, not here. Point them at "Use it on your own system"
in `README.md`.

## Rules for changes to the kit

- Run `python3 -m unittest discover tests` before saying a change works.
- No model ids and no prices in code or docs. The model comes from `KIT_MODEL`, and prices
  are arguments to `compare.py`. The one exception is a record of a run (an example's
  results and its write-up), which names the public model id the numbers came from.
- Anything that calls a real model spends money. Say how big the run is and get a yes first.
  `KIT_MODEL=fake` runs the example offline for plumbing checks. Its scores mean nothing.
- Say what was actually run. A new live run goes in `examples/support-desk/example-run/`
  with its results as they came out, including the bad ones. Keep "What has run on a real
  model" in `README.md` true, and say in the pull request when a change was only checked
  offline.
- The scripts in `skill/scripts/` stay dependency-free, since the skill gets copied into
  other repos on its own.

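The rules on model ids and spending fit together in one small gate: read the model from
`KIT_MODEL`, let `fake` through, and stop anything else until the person has said yes. This is
a sketch of that logic, not how the kit does it. `resolve_model`, its `approved` flag and the
choice to fail when `KIT_MODEL` is unset are all assumptions.

```python
import os


def resolve_model(approved=False, env=None):
    """Hypothetical helper: return the model to use, or refuse an unapproved live run."""
    env = os.environ if env is None else env
    model = env.get("KIT_MODEL")
    if not model:
        # Assumption: no default, so no model id has to be written into the code.
        raise RuntimeError("KIT_MODEL is not set")
    if model != "fake" and not approved:
        # Any value other than "fake" is treated as a real model that costs money.
        raise RuntimeError("live run: state its size and get a yes first")
    return model
```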