<!-- Copyright 2026 Anthropic PBC -->
<!-- SPDX-License-Identifier: Apache-2.0 -->

# Single agent loop kit

A starter kit for moving a multi-agent system (a router or orchestrator in front of
specialist subagents) toward one agent loop that loads skills and tools on demand. It is
the companion to the article
[Building agents: When to fold subagents into your main agent loop](https://claude.com/resources/articles/building-agents-when-to-fold-subagents-into-your-main-agent-loop).

> **Reference implementation. Not maintained and not accepting contributions.**

The kit does not assume a single loop always wins. It measures. Every change is scored on
the same eval before and after, and a subagent only goes away when the numbers say its
replacement holds.
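
As a rough sketch of that rule, the check below compares task completion on the same tasks
before and after a change. The function name, the result shape (task id to pass or fail
grades, one per repetition), the `tolerance` knob and the grades are all assumptions for
illustration, not the kit's own code.

```python
from statistics import mean


def replacement_holds(before, after, tolerance=0.0):
    """Hypothetical check: True if `after` completes tasks about as often as `before`."""
    # A comparison only means something if both runs used the same eval tasks.
    if before.keys() != after.keys():
        raise ValueError("both runs must be scored on the same tasks")
    # Average the repetitions within each task, then average across tasks.
    rate_before = mean(mean(grades) for grades in before.values())
    rate_after = mean(mean(grades) for grades in after.values())
    # `tolerance` (assumed) is how much completion rate you accept losing.
    return rate_after >= rate_before - tolerance


# Made-up grades: 1 is a pass, 0 is a fail.
before = {"refund": [1, 1], "shipping": [1, 0]}
after = {"refund": [1, 1], "shipping": [1, 1]}
print(replacement_holds(before, after))  # True
```

Completion is only one column of the comparison. Latency, tokens and cost also count
toward the decision.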

## The idea

1. **Measure.** Find the evals you already have, fill the gaps, and score the system as it
   is today. If you have none, the kit builds one with you.
2. **Combine.** Merge the subagents that always run together.
3. **Fold.** Turn each remaining subagent into a skill and tools in the main agent, one at
   a time, and compare. Keep the ones that earn their own context, and call them as tools.

Then keep it healthy: one small team owns the system prompt and the shared eval, and each
domain team owns its skills.
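
One way to spot subagents that "always run together" is to count, for each pair, the share
of their requests in which both ran (Jaccard overlap). This is a minimal sketch, assuming
each trace is a list of subagent names. The names, the metric and the threshold are
assumptions, and `coupling_map.py` may measure it differently.

```python
from collections import Counter
from itertools import combinations


def merge_candidates(traces, threshold=1.0):
    """Hypothetical helper: pairs of subagents whose overlap reaches `threshold`."""
    runs, together = Counter(), Counter()
    for trace in traces:
        agents = sorted(set(trace))  # count each subagent once per request
        runs.update(agents)
        together.update(combinations(agents, 2))
    pairs = []
    for (a, b), both in together.items():
        either = runs[a] + runs[b] - both  # requests where at least one of them ran
        if both / either >= threshold:
            pairs.append((a, b))
    return sorted(pairs)


# Made-up traces with hypothetical subagent names.
traces = [["orders", "shipping"], ["orders", "shipping", "faq"], ["faq"]]
print(merge_candidates(traces))  # [('orders', 'shipping')]
```

A threshold of 1.0 means the two never ran apart. Lower it to surface pairs that are
nearly always together.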

## Try it in ten minutes

`examples/support-desk` is a small, runnable support agent with a router and six subagents,
built so that the right answer for each subagent is known in advance. Follow
[`examples/support-desk/RUNBOOK.md`](examples/support-desk/RUNBOOK.md) to watch Claude Code
audit it, fold one subagent and print the before and after numbers.

Start with the free check. It needs no API key and spends nothing. Run this from the folder
that holds the kit (if you downloaded it as a zip, unzip it first):

```bash
cd single-agent-loop-kit/examples/support-desk
KIT_MODEL=fake python3 evals/run_eval.py --variant smoke
```

You should see nineteen lines ending in
`19 tasks ran on the offline stand-in model, 0 harness errors. The plumbing works.`
The stand-in follows keyword rules, so that run is not scored. Scores come from the real
run in the runbook.
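
To see why that run proves the plumbing but not the quality, here is a minimal sketch of a
keyword stand-in. The rules, the route names and both functions are assumptions, not the
example's actual stand-in model.

```python
# Hypothetical rules: the first keyword found in the request decides the route.
RULES = [("refund", "returns"), ("broken", "diagnostics")]


def fake_model(request):
    """Pick a route by keyword, with no network call and no understanding."""
    text = request.lower()
    for keyword, route in RULES:
        if keyword in text:
            return route
    return "fallback"  # assumed default when nothing matches


def smoke(requests, model):
    """Count harness errors only. Whether a route is correct is never checked."""
    errors = 0
    for request in requests:
        try:
            model(request)
        except Exception:
            errors += 1
    return errors


print(fake_model("I do not want a refund, it is just broken"))  # returns
print(smoke(["refund please", "hello"], fake_model))  # 0
```

The first request is misrouted and still raises no error, which is why a score from a
stand-in like this would mean nothing.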

## Use it on your own system

1. Copy the skill into your agent repo:

   ```bash
   git clone https://github.com/anthropics/single-agent-loop-kit
   cp -r single-agent-loop-kit/skill <your repo>/.claude/skills/single-agent-loop
   ```

2. Open Claude Code in your agent repo and say: `Run the single-agent-loop skill.`
3. The skill audits first, then stops to show you a verdict for each subagent: fold, merge,
   call as a tool, or keep. Correct anything it got wrong.
4. It then works the plan one change at a time. Each change gets its own eval run and a
   comparison, and you decide whether it stays.

The skill stops at the same points every time: after the audit, before any paid run, after
the baseline, and after each change. Each stop is a short check-in with what it found, what
it recommends and one question for you. Before a paid run, the check-in also includes a
token estimate.

You do not need an eval to start. If you have none, or none that tests the whole system,
the skill asks for some real requests and a safe way to run your system on a test request.
It then drafts about ten tasks and has you correct what "done" means for each one before it
runs them.
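
A task in that sense is a request plus a check for "done". The sketch below shows one
possible shape. The `Task` fields, the outcome dictionary and the toy system are
assumptions, not the format the skill writes.

```python
from dataclasses import dataclass
from typing import Callable


@dataclass
class Task:  # hypothetical layout
    id: str
    request: str
    done: Callable[[dict], bool]  # the part you review and correct


def run_tasks(tasks, system, reps=2):
    """Run each task `reps` times and record 1 for done, 0 for not done."""
    return {t.id: [int(t.done(system(t.request))) for _ in range(reps)] for t in tasks}


def toy_system(request):
    # Stands in for your safe, non-production way to run the system.
    return {"refund_issued": "refund" in request.lower()}


tasks = [
    Task("a", "Refund my order", lambda out: out["refund_issued"]),
    Task("b", "Where is my refund?", lambda out: not out["refund_issued"]),
]
print(run_tasks(tasks, toy_system))  # {'a': [1, 1], 'b': [0, 0]}
```

Checking the outcome rather than the wording of the reply lets one task score both the
multi-agent version and the single loop.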

The skill reads whatever orchestration code is in the repo, so it is not tied to a
framework. It keeps its notes in `single-loop/` in your repo.

## What's in the box

| Path | What it is |
| --- | --- |
| [`skill/SKILL.md`](skill/SKILL.md) | The front door. Short, and points at one step file at a time |
| [`skill/steps/00-audit.md`](skill/steps/00-audit.md) | Inventory every subagent and give each a verdict |
| [`skill/steps/01-baseline.md`](skill/steps/01-baseline.md) | Reuse your evals, fill gaps or build one if you have none, score today's system |
| [`skill/steps/02-merge.md`](skill/steps/02-merge.md) | Merge two subagents that always run together |
| [`skill/steps/03-fold.md`](skill/steps/03-fold.md) | Fold a subagent into a skill and tools |
| [`skill/steps/04-as-tool.md`](skill/steps/04-as-tool.md) | Keep a subagent, but call it as a tool with a structured result |
| [`skill/steps/05-upkeep.md`](skill/steps/05-upkeep.md) | Shrink the prompt, prune skills, settle ownership |
| [`skill/scripts/coupling_map.py`](skill/scripts/coupling_map.py) | From a trace export: which subagents carry the traffic and which run together |
| [`skill/scripts/compare.py`](skill/scripts/compare.py) | Two eval runs side by side: task completion, latency, model calls, tokens, cost |
| [`skill/scripts/chain_coverage.py`](skill/scripts/chain_coverage.py) | Checks the eval has a task for every chain of subagents production uses, so a dropped handoff cannot go unseen |
| [`skill/scripts/estimate.py`](skill/scripts/estimate.py) | Estimates tokens for the next eval run from one already measured, then shows the estimate next to the actual count |
| [`skill/templates/`](skill/templates) | Inventory, plan, skill, tool spec, subagent response schema, contribution rules, skill loader |
| [`reference_loop/loop.py`](reference_loop/loop.py) | A small single agent loop to read and copy from: parallel tool batches, skills on demand, tool search, budgets, a write gate, an optional verifier |
| [`examples/support-desk/`](examples/support-desk) | The runnable example, before (`app/`) and after (`single_loop/`) |
| [`examples/support-desk/example-run/`](examples/support-desk/example-run) | What two real runs look like: the plan, a baseline, one fold, one subagent called as a tool, and the comparisons |
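
The coverage check in that table comes down to comparing sets: chains seen in production
against chains the eval exercises. This is a minimal sketch, where a chain is a set of
subagents that run together and a task exercises it when it ran that whole set in the
baseline. The function and the names are hypothetical, and `chain_coverage.py` itself takes
a traces file, `.claude/hillclimb/<flow>` and `baseline` as its inputs.

```python
def uncovered_chains(traces, task_runs):
    """Hypothetical helper: production chains that no eval task exercises."""
    # A chain is a set of agents that run together.
    seen = {frozenset(trace) for trace in traces}
    ran = [set(agents) for agents in task_runs.values()]
    return sorted(sorted(chain) for chain in seen if not any(chain <= r for r in ran))


# Made-up traces and tasks.
traces = [["orders"], ["orders", "billing"], ["orders", "billing"]]
task_runs = {"a": ["orders"], "b": ["billing"]}
print(uncovered_chains(traces, task_runs))  # [['billing', 'orders']]
```

Both subagents have a task here, yet the handoff between them has none, so a fold that
dropped it would still pass the eval.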

## It leans on tools you already have

The steps hand off to these Claude Code commands instead of rebuilding them:

| Command | Used for |
| --- | --- |
| `/claude-api build-eval` | Building or extending the eval in step 1 (baseline) |
| `/claude-api hillclimb` | Tuning a skill or tool description when a fold comes up short |
| `/claude-api prompt-audit` | Finding instructions written for older models, in step 5 (upkeep) |
| `/claude-api cost-optimize` | Trimming spend once the design has settled |
| `/skill-creator` | Drafting and auditing skills (`/plugin install skill-creator@claude-plugins-official`) |
| `/skill-doctor` | Seeing what each skill costs and how often it is used |

The eval runner in the example writes the same results layout `/claude-api build-eval`
uses, so `/claude-api hillclimb` and its report work on it directly.

## When you don't need this kit

- **You have no subagents yet.** Start with one loop. Read `reference_loop/loop.py` and
  add tools and skills as testing shows you need them.
- **Your subagents earn their context.** Parallel research across fresh contexts,
  independent verification, or work that reads far more than the main agent needs
  afterwards are good reasons to keep a subagent. The audit will tell you so.
- **Your system cannot be scored yet.** Having no eval is fine: the baseline step builds
  one with you. But it needs two things only you can give: a way to run the system on a
  test request outside production, and someone who can say what a correct outcome is for
  the common requests. If either is missing, sort that out first. Without a score, a
  migration is a matter of opinion.
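
The first two cases can be sketched together: one loop that loads a skill on demand and
calls a subagent as a tool. The message format, the tool names, the turn budget and the
scripted model are all assumptions, and this is far smaller than `reference_loop/loop.py`.

```python
# Hypothetical skill text, kept out of the prompt until the model asks for it.
SKILLS = {"returns": "Check the order date before issuing a refund."}


def load_skill(name):
    return SKILLS[name]


def ask_specialist(question):
    # Stands in for a subagent with its own context. Only a short structured
    # result comes back, not everything it read.
    return {"status": "ok", "finding": f"nothing wrong with {question}"}


TOOLS = {"load_skill": load_skill, "ask_specialist": ask_specialist}


def run_loop(model, request, max_turns=5):
    """Alternate model turns and tool calls until an answer or the turn budget."""
    messages = [{"role": "user", "content": request}]
    for _ in range(max_turns):
        step = model(messages)
        if "answer" in step:
            return step["answer"]
        for name, arg in step["calls"]:
            messages.append({"role": "tool", "name": name, "content": TOOLS[name](arg)})
    raise RuntimeError("turn budget exhausted")


def scripted_model(messages):
    # Replaces a real model call: ask for two tools, then answer.
    if len(messages) == 1:
        return {"calls": [("load_skill", "returns"), ("ask_specialist", "the device")]}
    return {"answer": f"used {len(messages) - 1} tool results"}


print(run_loop(scripted_model, "Refund my broken device"))  # used 2 tool results
```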

## Cost

The audit reads code and costs what a Claude Code session costs. Eval runs call your model
for every task, rep and version, so the skill asks before every paid run and gives a token
estimate based on runs it has already measured. Start with ten tasks and two or three reps.
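
The arithmetic behind such an estimate can be sketched as below, assuming each task run
costs about the same as the measured average. The function and the token count are made up
for illustration, and `estimate.py` may do something more careful.

```python
def estimate_tokens(measured_tokens, measured_runs, tasks, reps, versions):
    """Hypothetical estimate: average tokens per task run, times the runs planned."""
    per_run = measured_tokens / measured_runs
    return round(per_run * tasks * reps * versions)


# Made-up measurement: 240,000 tokens over 12 tasks run twice each (24 task runs).
# Plan: 10 tasks, 3 repetitions, 2 versions (before and after), so 60 task runs.
print(estimate_tokens(240_000, 24, tasks=10, reps=3, versions=2))  # 600000
```

Tasks, repetitions and versions multiply, so doubling any one of them doubles the estimate.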

## Tests

```bash
python3 -m unittest discover tests
```

The tests need no API key. They cover the scripts, the reference loop, and an offline run
of both versions of the example.

## What has run on a real model

The example has had two runs, by one person on one model, both recorded as they came out in
[`examples/support-desk/example-run/`](examples/support-desk/example-run). The first covered
the audit, a twelve-task baseline and the returns fold. The second covered a seventeen-task
baseline and `diagnostics` called as a tool. Each write-up says what was removed from it
after the run and what the run did not show.

Not run on a real model: the merge and upkeep steps, the finished `single_loop/` version of
the example, tasks t18 and t19, starting from a repo with no eval, and the kit on any
system other than the example. The skill's wording also changed after the second run, and
no session has followed the reworded steps yet.

Changed after both runs and checked offline only:

- The reference loop: a write gate is required when a tool writes, subagent tokens count
  against the budget, a batch of tool calls is capped, and an answer the verifier rejects
  twice is withheld.
- The skill loaders refuse two skills with one name and a skill that links out of the folder.
- The scripts escape names from their input before printing them, and `compare.py` stops on
  a grade that is not a number.
- The example: each task names the customer who is signed in, the runner checks task ids,
  a subagent's write needs a write gate, the router refuses a call it did not declare, and
  `single_loop/` checks who owns a record.
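
Three of those guards (a required write gate, a capped batch and an ownership check) might
fit together as in this minimal sketch. The class names, the cap of four, the gate's
signature and the records are assumptions, not the reference loop's API.

```python
from dataclasses import dataclass
from typing import Callable


@dataclass
class Tool:  # hypothetical tool description
    name: str
    run: Callable[[dict], str]
    writes: bool = False


class ToolRunner:  # hypothetical
    def __init__(self, tools, write_gate=None, max_batch=4):
        # Fail at startup rather than letting an ungated write through later.
        if write_gate is None and any(tool.writes for tool in tools):
            raise ValueError("a write gate is required when a tool writes")
        self.tools = {tool.name: tool for tool in tools}
        self.write_gate = write_gate
        self.max_batch = max_batch  # assumed cap

    def run_batch(self, calls):
        if len(calls) > self.max_batch:
            raise ValueError("too many tool calls in one batch")
        results = []
        for name, args in calls:
            tool = self.tools[name]
            # Reads run freely. Writes run only if the gate approves.
            if tool.writes and not self.write_gate(name, args):
                results.append("refused")
            else:
                results.append(tool.run(args))
        return results


OWNERS = {"o1": "ana", "o2": "ben"}  # made-up records
SIGNED_IN = "ana"


def owns_record(name, args):
    # Approve a write only on a record the signed-in customer owns.
    return OWNERS.get(args["order"]) == SIGNED_IN


refund = Tool("refund", lambda args: f"refunded {args['order']}", writes=True)
runner = ToolRunner([refund], write_gate=owns_record)
print(runner.run_batch([("refund", {"order": "o1"}), ("refund", {"order": "o2"})]))
# ['refunded o1', 'refused']
```

The gate lives in code, not in the prompt, so the model cannot talk its way past it.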

## Support

This project is provided AS IS. Issues and pull requests are not monitored, so we cannot
guarantee fixes for bugs or implementation of feature requests. Fork it and adapt it to
your own system.

## License

Apache-2.0. See [LICENSE](LICENSE).
